<!-- Copyright 2026 Anthropic PBC -->
<!-- SPDX-License-Identifier: Apache-2.0 -->

# cma-test — "launch your managed agent" skill

## What this project is
A Claude Code **skill** (`launch-your-agent`) that helps a **technical founder** build whatever they want on **Claude Managed Agents (CMA)**: an internal worker, a piece of their product, or a customer-facing agent, recurring or one-off. The flow is interview → build kit → launch → eval → iterate → scheduled deployment (when it should run on a clock). It is general-purpose, not a workshop: no clock/"hour" framing and no "recurring task" requirement. The spine is iterative: scope a v0, launch and grade it, then layer upgrades as v1/v2 via NEXT-DIRECTIONS.

## Repo map (state as of 2026-06-15)
| Path | What it is |
|---|---|
| `cma-primitives.md` | Full inventory of CMA primitives/limits from the live docs (incl. **scheduled deployments** at `/managed-agents/scheduled-deployments`) |
| `.claude/skills/launch-your-agent/references/examples-bank.md` | **Sourced-only** archetypes (each traced to an official cookbook/doc), production proof-point links, §5 = other-ideas backlog |
| `ui/agent-overview-example.html` + `ui/overview.css` + `ui/build-sheet.example.json` | Example overview page (live-schema dashboard, kept identical to the skill's `overview-template.html` + `overview.css`) and example build sheet. Open the page locally in a browser. |
| `.claude/skills/launch-your-agent/` | **The skill**: SKILL.md (4 phases) + references/ (interview, cma-api, examples-bank, mock-connectors, overview-template + overview.css, build-sheet example). Also installed at `~/.claude/skills/launch-your-agent/` for testing; keep both copies in sync (the repo is the source of truth). |
| `.claude/skills/wrap-up/` | **Companion skill** `/wrap-up`: owns the close-out / status check for a built agent (overview refresh, primitives recap, run log, tailored extensions, hygiene sweep). Reuses launch-your-agent's references via `../launch-your-agent/references/`. Installed at `~/.claude/skills/wrap-up/`. launch-your-agent's Phase 4 invokes it. |
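
The table lists several copies that must stay identical. A minimal drift check could look like the sketch below. `check_drift` is a hypothetical helper (not part of the repo), and it assumes the template files live under the skill's `references/` folder.

```shell
# Hypothetical helper: report copies that differ from the repo source of truth.
# Usage: check_drift REPO_ROOT INSTALL_ROOT
check_drift() {
  repo=$1
  installed=$2
  # Assumption: overview-template.html and overview.css sit in references/.
  refs="$repo/.claude/skills/launch-your-agent/references"
  rc=0

  # The ui/ example must match the skill's template byte for byte.
  cmp -s "$repo/ui/agent-overview-example.html" "$refs/overview-template.html" ||
    { echo "drift: ui/agent-overview-example.html"; rc=1; }
  cmp -s "$repo/ui/overview.css" "$refs/overview.css" ||
    { echo "drift: ui/overview.css"; rc=1; }

  # Each installed skill must mirror its repo copy; diff names the differing files.
  for skill in launch-your-agent wrap-up; do
    diff -rq "$repo/.claude/skills/$skill" "$installed/$skill" || rc=1
  done

  return "$rc"
}
```

From the repo root, `check_drift . "$HOME/.claude/skills"` prints nothing and returns 0 when all copies match.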

## Key decisions
- Audience: technical founder, self-directed, inside Claude Code. Show the machinery (curl/`ant`), don't hide it.
- **Build what they need, scoped into versions** (not "defaults until earned"): the starting point is one agent, **Opus-class by default** (Sonnet when speed/cost matters more for the use case), full toolset, cloud env, **Outcome kickoff** (`user.define_outcome`, `max_iterations: 3`), drafts-only. Any primitive (connector, memory, custom tool/skill, schedule) still goes in v0 if the core job needs it and it can be wired now; everything else is laid out as numbered v1/v2 increments in NEXT-DIRECTIONS.
- **Open light, boundaries in context**: the opening is a couple of warm sentences + 2–3 archetype examples + the open question, with no version vocabulary, no boundaries block, and no process talk. Caveats/guardrails are raised briefly at the moment they matter. After the founder's first answer, **let them explain** (one open follow-up) before any suggestions, reshaping, or AskUserQuestion menus. Then ask one cluster of questions at a time, use AskUserQuestion for enumerable choices, and keep to at most one open-ended question per turn.
- **Don't undersell**: keep hard limits (sub-second latency, live phone calls) separate from defaults. Building a UI on top of the agent is fine (that's the generated-interface extension, not a limitation). Gated write-actions (`always_ask`, paper/sandbox variants) are possible even in v0 if the founder wants them; drafts-first is the recommendation, not a "never".
- **No spend-limit step** — the iteration bound (`max_iterations: 3`) is the only quiet cost default; mention runs cost cents, nothing required in the Console.
- **Never stop to wait for the key (heads-up early, hand over late)**: as soon as a credential is inevitable (API key, connector token/webhook), tell the founder where to get it (a "grab these while I stage" table rides with the brief) so they can fetch it in parallel; stage everything keyless meanwhile.
  - Handover: **check the shell env first** (many founders already have the key exported; skip the ask if so). Otherwise pre-create `my-agent/.env` (chmod 600, gitignored), and the founder either pastes the key into it via its absolute path or exports it in their own terminal, whichever is quicker for them.
  - Only hard rule: never into chat. Any key that touches a transcript must be rotated.
- **Connectors are named, not hidden, and they are mockable**: when delivery is asked for (email/Slack/etc.), state the guardrail (drafts-only + `always_ask` gate) and the connector route.
  - Slack and email both take real setup (app/OAuth/webhook + vault), so the **default is mock-in-v0, wire-for-real in v1**. If the founder wants to wire it now, do it, but pull the latest connector docs first.
  - Don't underbuild: if the core job needs a connector (credential on hand) or a memory store, it goes in v0 rather than being deferred reflexively.
  - Mocking means an outbox of schema-true payloads or a stubbed custom tool, so v1 is just the swap to the real MCP server + vault. `references/mock-connectors.md` has the patterns and typical endpoint schemas.
- **Voice**:
  - Warm welcome; no clinical process talk, time estimates, or unverified durations. Messages are compact and dense, with tables.
  - Consistent emoji shorthand for primitives (🤖 📦 🎯 ▶️ 🗓️ 🔌 🔐 🧠 🧪) in the brief, at ✅ checkpoints, and in the recap.
  - **Primitives keep their real names** (Outcome not "definition of done", Deployment not "schedule", Vault, Memory store, Evals; overview cards are renamed to match), each with a plain gloss on first use. Our own process shorthand stays plain ("the plan / your agent's folder", not "build kit").
  - Deferrals are always tagged not-possible, needs-credential, or out-of-scope.
  - Next steps are said once, at the wrap-up, plus 1–2 extensions tailored to their use case.
  - The pre-build read-back is a "CMA-shaped brief" (primitives table + v1/v2 section + eval table) approved via AskUserQuestion.
- **Next directions** (not "roadmap"/"guardrails"): whenever something doesn't belong in v0, Claude writes it to NEXT-DIRECTIONS.md *in the moment* (what it is, why it was deferred, how to build it), slotted into a numbered version (v1, v2, …) so the file reads as planned releases. "Not yet" always comes with "here's exactly how, in v1".
- **Celebratory close, owned by `/wrap-up`**: launch-your-agent's Phase 4 finalizes NEXT-DIRECTIONS, then invokes `/wrap-up`. The close is a moment, not a checklist read-out.
  - Sequence: congratulate them on shipping a managed agent → reopen the overview page → "here's what you built" (primitives recap table + run log) → "here's what's next" (1–2 tailored extensions).
  - Recap table columns: primitive · what it is · what we set · live ID · which overview card shows it; unused primitives point to NEXT-DIRECTIONS.
  - The hygiene sweep runs quietly: fix silently and surface only what the founder must act on. **No cost notes** anywhere unless asked.
  - Dashboard and recap always show the full model slug (e.g. `claude-opus-5-5`), never just "Opus-class".
- **Evals**: the founder's real past cases form the golden set; case 1 is the build input and the rest are held back. The rubric is the per-run grader. If there are no past cases, today's verified output is saved as case 1 at close. Re-run evals before promoting a new agent version to the deployment.
- **Overview page is describe-only but styled as a live schema**: a warm-light schematic (trigger → worker-in-environment → output & grading nodes, run-log lane, version rail), not doc cards. Keep it skimmable: no never-dos or audience prose on the page; the Console still covers live observability.
  - Styling lives in a sibling `overview.css` (linked, never inlined) that the skill copies once into `my-agent/`.
  - The HTML is **written once and Edited in place** thereafter (any slot whose build-sheet field changed). It is also the **closing interface**: reopened in the browser at the end with run log, verdicts, schedule, and Console links.
  - A **generated interface** (graphical output, a results viewer over the Files/Sessions API, or a way to interact with the agent, whatever suits the need) is a standard *tailored extension* offer, never a v0 default.
- **Scheduled deployments**: native (`POST /v1/deployments`, cron + timezone, manual `/run` test, explicit `-X POST`). They are the Phase 4 finale **only when the use case is actually recurring** (don't schedule one-off or event-driven agents just to have a finale). `initial_events` are replayed verbatim on every run, so kickoff text must use relative dates, never literal ones.
- **Sourcing rule** for examples: only officially-grounded examples in the interview menu; our own ideas live in examples-bank §5 (other-ideas backlog).
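
The key handover decision (env first, then a locked-down `my-agent/.env`) can be sketched as follows. `prepare_key` is a hypothetical helper; `ANTHROPIC_API_KEY` is the variable name the skill checks for.

```shell
# Hypothetical helper: stage the key handover without ever printing the key.
# Usage: prepare_key [AGENT_DIR]   (defaults to my-agent)
prepare_key() {
  dir=${1:-my-agent}

  # The key is exported as ANTHROPIC_API_KEY.
  if [ -n "${ANTHROPIC_API_KEY:-}" ]; then
    echo "key found in shell env; no ask needed"
    return 0
  fi

  mkdir -p "$dir" || return 1
  env_file="$(cd "$dir" && pwd)/.env"   # absolute path to hand to the founder

  # The placeholder (a single ANTHROPIC_API_KEY= line) is pre-created with the
  # Write tool; a shell "> .env" redirect is typically permission-blocked.
  if [ ! -e "$env_file" ]; then
    echo "create $env_file with the Write tool first" >&2
    return 1
  fi
  chmod 600 "$env_file"

  # Gitignore the file; add the entry only once.
  grep -qxF '.env' "$dir/.gitignore" 2>/dev/null || echo '.env' >> "$dir/.gitignore"

  echo "paste the key into $env_file (never into chat)"
}
```

The helper only tests whether the variable is non-empty, so the key's value never lands in the transcript.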
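
Because `initial_events` are replayed verbatim, a literal date in the kickoff text goes stale after the first scheduled run. A rough pre-deploy lint is sketched below. `check_relative_dates` is a hypothetical helper, it assumes the kickoff text is saved in a file, and it only recognizes ISO dates and English "Month day" forms.

```shell
# Hypothetical helper: fail when kickoff text contains a literal date.
# Usage: check_relative_dates KICKOFF_FILE
check_relative_dates() {
  [ -r "$1" ] || { echo "cannot read $1" >&2; return 2; }

  # Assumption: English month names, full or abbreviated, capitalized.
  months='Jan(uary)?|Feb(ruary)?|Mar(ch)?|Apr(il)?|May|June?|July?'
  months="$months|Aug(ust)?|Sep(tember)?|Oct(ober)?|Nov(ember)?|Dec(ember)?"

  # Print each offending line (ISO date or "Month day") with its line number.
  if grep -nE "[0-9]{4}-[0-9]{2}-[0-9]{2}|($months) [0-9]{1,2}" "$1"; then
    echo "literal date found; use relative wording such as 'the last 7 days'" >&2
    return 1
  fi
  return 0
}
```

A pass is not proof (formats like `15/06` slip through), so the kickoff text still deserves a read before the manual `/run` test.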

## Testing the skill
- Trigger: `/launch-your-agent` (project or installed copy); `/wrap-up` for the close-out.
- **Run tests inside `test-runs/run-NN/`** (gitignored scratch space, safe to delete) so the generated `./my-agent/` folder doesn't pollute the repo root.
- During a test, log every friction point / missing instruction; fix SKILL.md + references in the **repo** copy, then re-sync to `~/.claude/skills/`.
- Test-run logs and outstanding follow-ups live in `CLAUDE.local.md` (untracked), not here.
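
The test loop above (fresh scratch folder, then re-sync after fixes) might be scripted like this. `next_run_dir` and `resync_skills` are hypothetical helpers, and the sketch assumes the installed copies hold no local edits worth keeping, since the repo is the source of truth.

```shell
# Hypothetical helper: create the first unused test-runs/run-NN/ and print its path.
next_run_dir() {
  root=${1:-test-runs}
  n=1
  while [ -e "$(printf '%s/run-%02d' "$root" "$n")" ]; do
    n=$((n + 1))
  done
  dir=$(printf '%s/run-%02d' "$root" "$n")
  mkdir -p "$dir" && echo "$dir"
}

# Hypothetical helper: replace the installed skills with the repo copies.
# Usage: resync_skills REPO_ROOT [INSTALL_ROOT]
resync_skills() {
  repo=$1
  dest=${2:-$HOME/.claude/skills}
  mkdir -p "$dest" || return 1
  for skill in launch-your-agent wrap-up; do
    src="$repo/.claude/skills/$skill"
    [ -d "$src" ] || return 1   # never delete an installed copy without a source
    # Assumption: the installed copy is disposable. Removing it first also drops
    # files that were deleted in the repo.
    rm -rf "${dest:?}/$skill" || return 1
    cp -R "$src" "$dest/$skill" || return 1
  done
}
```

From the repo root, `cd "$(next_run_dir)"` starts a test, and `resync_skills .` pushes fixes to the installed copies.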
