<!-- Copyright 2026 Anthropic PBC -->
<!-- SPDX-License-Identifier: Apache-2.0 -->

# launch-your-agent

A [Claude Code](https://code.claude.com) skill that helps a technical founder build whatever they want on **Claude Managed Agents (CMA)**: an internal worker, a piece of their product, or a customer-facing agent. It interviews you about what you want to build, scopes a v0, launches it in your own account, grades it against your own definition of done, and iterates. If the agent should run on a clock, the skill puts it on a scheduled deployment. Anything too big for v0 is laid out as an explicit v1/v2 plan.

> Reference implementation. Not maintained and not accepting contributions. Licensed under [Apache 2.0](./LICENSE).
>
> This is an educational skill that walks you through composing managed-agent primitives to solve your problem. Because it explains each step, it's more token-intensive than a purpose-built agent would be.

## Quickstart

```bash
git clone https://github.com/anthropics/launch-your-agent.git
cd launch-your-agent
claude
```

Then, at the Claude Code prompt, type:

```
/launch-your-agent
```

Claude Code picks up the skills in `.claude/skills/` automatically when you run it inside this folder, so there is nothing to install.
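
If the command doesn't show up, first check that you started `claude` from the repo root. A minimal sketch of that check, assuming each skill is a folder containing a `SKILL.md` and that the slash command matches the folder name (`list_skills` is a hypothetical helper, not part of this repo):

```bash
# Hypothetical helper: print one slash command per skill folder under <root>/.claude/skills.
# Assumption: each skill folder holds a SKILL.md and the command name equals the folder name.
list_skills() {
  local root="${1:-.}" f
  for f in "$root"/.claude/skills/*/SKILL.md; do
    [ -f "$f" ] || continue   # an unmatched glob stays literal, so skip it
    printf '/%s\n' "$(basename "$(dirname "$f")")"
  done
}

list_skills .
```

Under those assumptions, the repo root should list `/launch-your-agent` and `/wrap-up`; empty output suggests you are in the wrong folder.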

When you're done (or any time later), `/wrap-up` refreshes the overview page, recaps every primitive you now own, and suggests the next 1–2 upgrades.

## What you need

- Claude Code installed and signed in.
- An Anthropic API key for **your own** account. You create it during the flow (platform.claude.com → API keys), and it goes into a local `.env` file, never into the chat. Runs cost cents.
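
One way to get the key into `.env` without it landing in the chat or your shell history is sketched here. The skill keeps the key as `ANTHROPIC_API_KEY` in `my-agent/.env`, which it pre-creates with an empty `ANTHROPIC_API_KEY=` placeholder line; `save_key` is a hypothetical helper.

```bash
# Hypothetical helper: read a key from stdin without echoing it and append it to an env file.
# An empty ANTHROPIC_API_KEY= placeholder line doesn't count as a key.
save_key() {
  local file="${1:-my-agent/.env}" key
  if grep -q '^ANTHROPIC_API_KEY=.' "$file" 2>/dev/null; then
    echo "$file already has a key; not changing it" >&2
    return 1
  fi
  printf 'Paste API key: ' >&2
  IFS= read -rs key || return 1   # -s hides the input, -r keeps backslashes literal
  echo >&2
  [ -n "$key" ] || return 1       # refuse an empty key
  touch "$file" && chmod 600 "$file" || return 1   # owner-only access before writing
  printf 'ANTHROPIC_API_KEY=%s\n' "$key" >> "$file"
}
```

Run `save_key my-agent/.env` in a regular Bash terminal, paste the key, and press Enter. Before committing anything, `git check-ignore my-agent/.env` prints the path if Git ignores the file and prints nothing if it doesn't.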

## What you walk away with

- A live managed agent in your Console (agent + environment + graded run, plus a scheduled deployment if your task recurs).
- A `my-agent/` folder: the build sheet, the exact API payloads, a resumable launch script, an eval scaffold, an overview page, and a `NEXT-DIRECTIONS.md` laying out v1/v2.
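
"Resumable" usually means a rerun skips whatever already succeeded instead of creating duplicates. A minimal sketch of that pattern, assuming each step returns an ID that gets checkpointed to disk; the generated script may work differently. `STATE_DIR`, `step`, `launch`, and the three stub functions are hypothetical and make no API calls.

```bash
# Hypothetical checkpoint folder; a real script would use a fixed path so state survives reruns.
STATE_DIR="${STATE_DIR:-$(mktemp -d)}"

# Run a command once and save the ID it prints; skip it if an ID is already saved.
step() {
  local name="$1" id
  shift
  local marker="$STATE_DIR/$name.id"
  if [ -s "$marker" ]; then
    echo "skip $name ($(cat "$marker"))"
    return 0
  fi
  id="$("$@")" || return 1   # on failure nothing is saved, so the next run retries
  printf '%s\n' "$id" > "$marker"
  echo "done $name ($id)"
}

# Hypothetical stubs standing in for the real API calls; the IDs are made up.
create_agent()       { echo "agent-demo"; }
create_environment() { echo "env-demo"; }
start_run()          { echo "run-demo"; }

# Stop at the first failing step.
launch() {
  step agent create_agent &&
    step environment create_environment &&
    step run start_run
}

launch   # with an empty STATE_DIR, every step runs
launch   # second pass: every step is skipped
```

Saving the ID rather than a bare "done" flag lets later steps refer to resources that earlier steps created.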

## Repo layout

| Path | What it is |
|---|---|
| `.claude/skills/launch-your-agent/` | The main skill: four phases (interview → stage & launch → grade & iterate → run without you), plus references (interview mapping, verified API call shapes, examples bank, overview template) |
| `.claude/skills/wrap-up/` | Companion skill: explicit close-out / status check for a built agent |
| `cma-primitives.md` | Inventory of CMA primitives and limits, from the public docs |
| `interview-to-config.md` | Background: how interview answers map to CMA primitives |
| `examples-bank.md` | Sourced example agents and production proof points |
| `ui/` | Example overview page + build sheet |

The CMA documentation is the source of truth for the API: https://platform.claude.com/docs/en/managed-agents/overview
