<!-- Copyright 2026 Anthropic PBC -->
<!-- SPDX-License-Identifier: Apache-2.0 -->

# Claude Managed Agents — Features & Primitives Inventory

> Source: full read of https://platform.claude.com/docs/en/managed-agents/* on 2026-06-14; refreshed against the live docs and the public release notes on 2026-09-21.
> Truth order if anything here drifts: **live public docs win** over this file.
> This is the design substrate for the "launch your agent in ~60 min" skill.

## What CMA is

A **hosted agent harness**. You define an agent (model, prompt, tools); Anthropic runs the agent loop, tool execution, and a **sandboxed Linux container** server-side. The alternative is the Messages API (you build your own loop). CMA is for **long-running, asynchronous, stateful** work.

- **Beta:** every request needs the header `anthropic-beta: managed-agents-2026-04-01` (the SDK sets it automatically). Enabled by default for all API accounts. On the `/v1/memory_stores…` endpoints the docs now send `agent-memory-2026-07-22` in its place; sending both on one call returns a 400 (see Memory stores).
- **API base:** `https://api.anthropic.com/v1` + `-H "anthropic-version: 2023-06-01"`. Many examples also append `?beta=true` on the URL.
- **Two surfaces:** `ant` CLI (`brew install anthropics/tap/ant`, or release binary, or `go install`) and curl/SDK (Python, TS, Java, Go, C#, Ruby, PHP). Plus a **Console** UI (platform.claude.com → Managed Agents) with the session list and a session viewer: timeline minimap, transcript grouped by model request, and an Inspector panel (Session · Events · Tools · Resources · Threads tabs, incl. cost and spend against a budget). The session viewer is for Developer and Admin roles only.
- **CLI extras:** `ant beta:sessions connect <session_id>` (`ant` ≥ 1.32.0) attaches an interactive terminal to a session — follow it live, send messages, interrupt, allow/deny waiting tool calls; `--web` opens the Console session viewer from a local server instead. Needs a real terminal, so scripts use `ant beta:sessions:events stream` / `send`. `ant apply` (`ant` ≥ 1.30.0) creates and updates agents, environments, skills, memory stores and deployments from files in a repo and records their IDs in a `claude-lock.json` lockfile you commit.
- **Not eligible** for Zero Data Retention or HIPAA BAA (stateful by design). You can delete sessions/files anytime.
- **In-Claude-Code helper:** `/claude-api managed-agents-onboard` gives a guided setup.
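
The header rule is easy to get wrong in raw HTTP, so here is a minimal sketch of picking exactly one beta value per call. `cma_headers` is a hypothetical helper, the `x-api-key` and `content-type` headers are assumed rather than taken from this inventory, and it only covers Managed Agents and memory-store calls.

```python
MANAGED_AGENTS_BETA = "managed-agents-2026-04-01"
MEMORY_BETA = "agent-memory-2026-07-22"


def cma_headers(path: str, api_key: str) -> dict[str, str]:
    """Hypothetical helper: build headers for one raw HTTP call to `path`."""
    # Memory-store endpoints swap the beta value; the two are never combined.
    is_memory = path.startswith("/v1/memory_stores")
    return {
        "x-api-key": api_key,  # assumption: standard API-key header
        "anthropic-version": "2023-06-01",
        "anthropic-beta": MEMORY_BETA if is_memory else MANAGED_AGENTS_BETA,
        "content-type": "application/json",  # assumption: JSON bodies
    }
```

Choosing the value from the path, instead of appending to a shared header, makes the both-headers 400 impossible by construction.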

---

## The 4 core primitives

| Primitive | What it is | ID prefix |
|---|---|---|
| **Agent** | Reusable, **versioned** config: model + system prompt + tools + MCP servers + skills (+ multiagent roster) | `agent_…` |
| **Environment** | Where sessions run: Anthropic cloud sandbox, or self-hosted. **Not versioned.** | (env id) |
| **Session** | One running agent instance in an environment; holds conversation history + sandbox state | `sesn_…` |
| **Events** | Bi-directional messages: you send `user.*`/`system.*`; you receive `agent.*`/`session.*`/`span.*` | (event ids) |

Minimal launch = create agent → create environment → create session → send a user event (or define an outcome). The agent provisions a sandbox, runs the loop, executes tools, streams events, and emits `session.status_idle` when done.
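
A minimal sketch of that four-call sequence, with the HTTP transport injected as a `post` callable. The create paths (`/v1/agents`, `/v1/environments`, `/v1/sessions`), POSTing to the events path, the `events` wrapper, the message `content` shape, the `id` response field and the demo names are all assumptions; check them against the live docs.

```python
from typing import Any, Callable

# `post(path, body)` is a hypothetical transport that returns the parsed JSON.
Post = Callable[[str, dict[str, Any]], dict[str, Any]]


def launch(post: Post, task: str) -> str:
    """Create agent, environment and session, then send the first event."""
    agent = post("/v1/agents", {  # assumed path
        "name": "demo-agent",  # hypothetical name
        "model": "claude-opus-5-5",
        "tools": [{"type": "agent_toolset_20260401"}],
    })
    env = post("/v1/environments", {  # assumed path
        "name": "demo-env",  # hypothetical name
        "config": {"type": "cloud"},
    })
    session = post("/v1/sessions", {  # assumed path; session starts idle
        "agent": agent["id"],
        "environment_id": env["id"],
    })
    # The user event is what starts the work (body shape is an assumption).
    post(f"/v1/sessions/{session['id']}/events", {
        "events": [{
            "type": "user.message",
            "content": [{"type": "text", "text": task}],
        }],
    })
    return session["id"]
```

In practice the agent and environment are created once and reused, so later runs only repeat the last two calls.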

---

## Agent

**Config fields:** `name` (required), `model` (required), `system`, `tools`, `mcp_servers`, `skills`, `multiagent`, `description`, `metadata`.

- **model:** any Claude 4.5-family or later. String form `"claude-opus-5-5"`, or object form `{"id":"claude-opus-5-5", …}` with optional `speed` (`"fast"` for fast mode — Opus 5.5, Opus 5 and Opus 4.8 only), `effort` (`low` | `medium` | `high` | `xhigh` | `max`) and `inference_geo` (`"us"` | `"global"`). Response stores the object with defaults filled in (`speed: standard`, the model's default `effort`).
- **`inference_geo`** pins where **model inference** runs for sessions on this agent (Claude 4.6 and later models only; 400 on older ones; `"us"` is priced at 1.1×; unset = the workspace's default geo). It does not move where data is stored or where the sandbox runs. Must be allowed by the workspace's `allowed_inference_geos`; in a multiagent roster every pin must match or all be unset. Can also be set per session through an `agent_with_overrides` `model` override.
- **Versioning:** create once, reference by ID forever. Each config-changing update mints a **new version** (`version` starts at 1, increments). No-op updates return the existing version.
- **Update semantics:** `version` is optional — pass the current one as a concurrency guard (mismatch → 409), or omit it to apply unconditionally (last write wins). Omitted fields preserved. Scalars replaced (`system`/`description` clearable with `null`; `model`/`name` mandatory). **Array fields `tools`/`mcp_servers`/`skills` are FULL replacement** — omit to preserve, `null`/`[]` to clear. `metadata` merges per-key (set a key to `null` to delete it).
- **Lifecycle:** Update (new version) · List versions (full history) · Archive (read-only; existing sessions keep running, new sessions can't reference it).
- **Sessions can pin a version**: pass `agent` as string = latest; as `{"type":"agent","id":…,"version":N}` = pinned; as `{"type":"agent_with_overrides","id":…}` plus any of `model`/`system`/`tools`/`mcp_servers`/`skills` = per-session overrides (each field you pass replaces the agent's in full; the agent itself and its version are unchanged).
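
The update rules mix three behaviors (replace, full array replacement, per-key merge), so a local model helps predict what a patch will do. This is a sketch of the semantics as described here, not the server's code; `apply_update`, `VersionConflict` and the sample values are hypothetical, and it assumes the stored agent always has a `metadata` dict.

```python
import copy

ARRAY_FIELDS = {"tools", "mcp_servers", "skills"}


class VersionConflict(Exception):
    """Hypothetical stand-in for the 409 response."""


def apply_update(agent: dict, patch: dict) -> dict:
    """Return the agent as it would look after `patch` (local model only)."""
    expected = patch.get("version")
    if expected is not None and expected != agent["version"]:
        raise VersionConflict(f"current version is {agent['version']}")
    updated = copy.deepcopy(agent)
    for key, value in patch.items():
        if key == "version":
            continue  # concurrency guard, not a config field
        if key == "metadata":
            # Per-key merge; a None (null) value deletes the key.
            merged = {**updated["metadata"], **value}
            updated["metadata"] = {k: v for k, v in merged.items() if v is not None}
        elif key in ARRAY_FIELDS:
            updated[key] = list(value or [])  # full replacement; None clears
        elif value is None and key in ("name", "model"):
            raise ValueError(f"{key} cannot be cleared")
        else:
            updated[key] = value  # scalar replacement
    if updated != agent:
        updated["version"] += 1  # no-op updates keep the existing version
    return updated


# Hypothetical sample agent and patch.
v1 = {"name": "a", "model": "claude-opus-5-5", "version": 1,
      "tools": [{"type": "agent_toolset_20260401"}], "metadata": {"team": "x"}}
v2 = apply_update(v1, {"version": 1, "metadata": {"team": None, "env": "prod"}})
```

To add one tool, read the current `tools` array, append to it and send the whole array back; sending only the new entry drops the rest.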

---

## Environment

Created once, referenced by many sessions; **each session gets its own fresh isolated container** (no shared filesystem). Not versioned, so keep your own log if you change one.

- **`config.type`:** `cloud` (Anthropic-managed) or `self_hosted` (your infra, via `ant beta:worker`).
- **`config.packages`:** pre-install + cache across sessions. Managers: `apt`, `cargo`, `gem`, `go`, `npm`, `pip` (run alphabetically). Version pinning supported (`pandas==2.2.0`, `express@4.18.0`, etc.). With `limited` networking, `packages` requires `allow_package_managers: true` — otherwise the request is a 400.
- **`config.networking`:**
  - `unrestricted` (default) — full outbound minus a safety blocklist.
  - `limited` — only `allowed_hosts` (bare hostnames / `*.wildcard`, no scheme) + booleans `allow_mcp_servers` (default false) and `allow_package_managers` (default false). Recommended for production (least privilege).
  - Networking does NOT affect the `web_search`/`web_fetch` tools — they run on Anthropic's servers, not in the sandbox. Restrict those with per-tool `allowed_domains` / `blocked_domains` (see Tools).
- **Pre-installed runtimes** out of the box (languages, databases, utilities); the Sandbox reference page has the list.
- **Lifecycle:** list · retrieve · archive (read-only; running sessions continue) · delete (only if no sessions reference it). `name` must be unique per org+workspace.
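
A sketch of a least-privilege config plus a client-side check for the two `limited` networking rules above. The `networking.type` key, the manager-to-list shape of `packages`, the example host and `check_env_config` itself are assumptions.

```python
def check_env_config(config: dict) -> list[str]:
    """Hypothetical pre-flight check; returns a list of problems found."""
    # Assumption: the networking mode lives under a "type" key.
    net = config.get("networking", {"type": "unrestricted"})
    if net["type"] != "limited":
        return []
    problems = []
    if config.get("packages") and not net.get("allow_package_managers", False):
        problems.append("packages need allow_package_managers: true")
    for host in net.get("allowed_hosts", []):
        if "://" in host:
            problems.append(f"{host}: use a bare hostname, no scheme")
    return problems


config = {
    "type": "cloud",
    "packages": {"pip": ["pandas==2.2.0"]},  # assumed shape: manager -> list
    "networking": {
        "type": "limited",
        "allowed_hosts": ["*.example.com"],  # hypothetical host
        "allow_package_managers": True,
    },
}
```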

---

## Session

Two-step: **create** (provisions sandbox, starts `idle`) → **send event** to start work. Or one call: pass `initial_events` on create (up to 50 `user.message` / `user.define_outcome` events) and the session is created already `running`. Acts as a state machine; events drive execution.

- **Create fields:** `agent` (id string, pinned object, or overrides object), `environment_id`, `title`, `vault_ids[]`, `resources[]`, `initial_events[]`, `budget`.
- **`resources[]`** can attach: **`memory_store`**, **`file`**, and **`github_repository`** resources. (Memory stores and repositories attach only at creation — a repository's token can be rotated later, but to mount a different repo you start a new session; file resources can be added/removed on a running session.)
- **Statuses:** `idle` (waiting for input/tool confirmation; sessions created without `initial_events` start here) · `running` · `rescheduling` (transient retry) · `terminated` (unrecoverable error, or the session was archived — a session that simply finishes its work goes `idle`, not `terminated`).
- **Mid-session agent update:** can update a session's `agent.tools` and `agent.mcp_servers` (incl. permission policies and the web tools' domain lists) **without a new agent version** — session-local, full-replacement, session must be `idle` (interrupt first if running).
- **Checkpointing & resume:** on idle, the sandbox is checkpointed (filesystem, installed packages, files). Resume by sending a `user.message`. **Sandbox state is kept 30 days from when the sandbox was created**; activity does not extend the window (history is kept until deleted). After that a resumed session starts from a fresh sandbox, so have the agent write anything that matters to outputs.
- **`usage` field:** cumulative `input_tokens`, `output_tokens`, `cache_read_input_tokens`, a `cache_creation` breakdown (5-min / 1-hour entries), `list_cost` (whole US cents, priced at public list rates), `active_seconds`, `server_tool_use` counts. 5-min cache TTL by default. The same snapshot is emitted as a `session.usage` event right before every idle. Use for cost tracking; to enforce a cap use a session budget (below).
- **Budget (per-session spend cap):** optional `budget: {"type":"limit","max_list_cost":{"amount":"2500","currency":"USD"}}`, which can only be attached at session create (`amount` = whole US cents as a string → $25.00; `USD` only). Priced at public **list cost** (tokens + web searches + running time, not your contracted price) and checked between model requests, so spend can overshoot by the request in flight. At the cap → `idle`, `stop_reason: budget_reached` (history + sandbox kept); to resume, raise the cap or remove it with `null` (one-way: it can't be set again). One cap is shared by all multiagent threads; deployments copy theirs onto each run.
- **Ops:** retrieve · list (filter `agent_id`) · update · archive (preserves history, blocks new events; can't archive `running`) · delete (removes record+events+sandbox; can't delete `running`). Memory stores/vaults/skills/environments/agents and files you uploaded survive session deletion; files the session itself produced are scoped to it and are deleted with it — download what you need first.
- **Deliverables convention:** agent writes outputs to `/mnt/session/outputs/`; fetch via Files API scoped `?scope_id=<session_id>`.
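
The budget is the session field with real arithmetic in it. A small sketch of building the object from dollars and of why spend can pass the cap; both helpers and the request costs are hypothetical, and stopping once spend is at or above the cap is an assumption.

```python
from decimal import Decimal


def make_budget(usd: str) -> dict:
    """Hypothetical helper: dollars -> budget object (whole cents as a string)."""
    cents = Decimal(usd) * 100  # Decimal avoids float rounding on money
    if cents != cents.to_integral_value():
        raise ValueError("amount must be whole cents")
    return {"type": "limit",
            "max_list_cost": {"amount": str(int(cents)), "currency": "USD"}}


def spend_until_cap(request_costs_cents: list[int], budget: dict) -> int:
    """Local model: the cap is checked between requests, never mid-request."""
    cap = int(budget["max_list_cost"]["amount"])
    spent = 0
    for cost in request_costs_cents:
        if spent >= cap:  # assumption: stop at or above the cap
            break
        spent += cost  # a request that has started is billed in full
    return spent


budget = make_budget("25.00")
spent = spend_until_cap([1000, 1000, 1000, 1000], budget)  # → 3000
```

Here the third request starts at $20.00, under the $25.00 cap, and ends at $30.00, so leave headroom for one request when the cap has to hold.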

---

## Events

`{domain}.{action}` naming. Every event has `processed_at` (null = queued).

**User events (you send):** `user.message` · `user.interrupt` (stop mid-execution; can pair with a follow-up message) · `user.custom_tool_result` · `user.tool_confirmation` (allow/deny gated tools) · `user.define_outcome` · `user.tool_result` (self-hosted only).

**System event:** `system.message` appends system-level guidance mid-session (it adds to the session's system context; the agent's `system` field itself is fixed for the session). **Only on models that support mid-conversation system messages**, per the docs today: Claude Fable 5.1, Mythos 5.1, Fable 5, Mythos 5, Opus 5.5, Opus 5 and Opus 4.8; other primary models reject it. Carries 1–1000 text items; while the session is waiting on `requires_action`, it is only accepted after a tool result in the same request.

**Agent events (you receive):** `agent.message` · `agent.thinking` · `agent.tool_use` / `agent.tool_result` · `agent.mcp_tool_use` / `agent.mcp_tool_result` · `agent.custom_tool_use` · `agent.thread_context_compacted` (auto context compaction) · `agent.thread_message_received` / `agent.thread_message_sent` (multiagent).

**Session events:** `session.status_running` · `session.status_idle` (carries `stop_reason`: `end_turn`, `requires_action`, `budget_reached`, etc.) · `session.status_rescheduled` · `session.status_terminated` · `session.deleted` · `session.updated` · `session.error` (typed `error` + `retry_status`) · `session.usage` (cumulative usage + list cost snapshot, emitted right before every idle) · plus `session.thread_*` (multiagent).

**Span events (observability):** `span.model_request_start`/`_end` (with `model_usage` token counts) · `span.outcome_evaluation_start`/`_ongoing`/`_end`.

**Streaming:** SSE at `/v1/sessions/:id/events/stream?beta=true`. **Open stream BEFORE sending events** (only post-open events delivered). Reconnect pattern: open stream → list history to seed seen-IDs → tail live, skipping seen. List past events at `/v1/sessions/:id/events` (filter with `types[]=`). **Live text previews (opt-in):** add `event_deltas[]=agent.message` to the stream URL to get stream-only `event_start` / `event_delta` events while the model is still writing; best-effort and never persisted — the buffered `agent.message` that follows is the record.
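
The reconnect pattern can be sketched transport-free. `open_stream` and `list_history` are hypothetical callables wrapping the SSE and list endpoints; the sketch assumes every event has an `id` field and that live text previews are off.

```python
from typing import Callable, Iterable, Iterator

# Hypothetical callables: each returns an iterable of event dicts.
Source = Callable[[], Iterable[dict]]


def reconnect(open_stream: Source, list_history: Source,
              seen: set[str]) -> Iterator[dict]:
    """Yield each event once; keep `seen` across reconnects."""
    # Open first: anything emitted while history is being listed still
    # arrives on the stream, so nothing falls into a gap.
    stream = open_stream()
    for source in (list_history(), stream):
        for event in source:
            if event["id"] in seen:  # assumption: events carry an "id"
                continue  # already delivered, or in both history and stream
            seen.add(event["id"])
            yield event
```

Listing history first and opening the stream second would lose any event emitted between the two calls.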

**Steering:** send a `user.message` mid-run (agent may pick it up at next turn boundary). **Interrupt + redirect:** send `user.interrupt` then `user.message`.

---

## Tools

Enable the prebuilt toolset with `{"type":"agent_toolset_20260401"}`. Tools (all on by default): `bash`, `read`, `write`, `edit`, `glob`, `grep`, `web_fetch`, `web_search`. (Tool output over 100,000 characters — about 25k tokens — auto-spills to a sandbox file with a truncated preview.)

- **Disable specific:** `configs:[{"name":"web_fetch","enabled":false}]`.
- **Allow-list only:** `default_config:{"enabled":false}` + per-tool `configs[].enabled:true`.
- **Restrict the web tools' reach:** `allowed_domains` **or** `blocked_domains` (one or the other; 1–64 plain hostnames, subdomains covered) on the `web_search` / `web_fetch` entries in `configs`; each tool has its own list. Blocked `web_fetch` → error result `url_not_allowed`; `web_search` omits disallowed results. Same entries take `max_content_tokens` (`web_fetch`) and `user_location` (`web_search`). Environment networking and the Console's org-level web settings don't apply here.
- **Custom tools** (`{"type":"custom", name, description, input_schema}`): client-executed. Flow = `agent.custom_tool_use` → session idles `requires_action` → you run it → `user.custom_tool_result` (with `custom_tool_use_id`). Best practices: very detailed descriptions, consolidate related ops under one tool with an `action` param, namespace names, return high-signal output only.
- **MCP toolset:** `{"type":"mcp_toolset","mcp_server_name":"…"}` referencing an entry in the agent's `mcp_servers`.
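
A sketch of a `tools` array that combines an allow-list, a domain-restricted `web_fetch` and one consolidated custom tool, plus the reply event for that tool. The helper names, the `tickets_manage` tool, the domain and the result `content` shape are assumptions.

```python
def allow_only(enabled: list[str], fetch_domains: list[str]) -> dict:
    """Hypothetical helper: disable the toolset, then re-enable named tools."""
    configs = []
    for name in enabled:
        entry = {"name": name, "enabled": True}
        if name == "web_fetch":
            entry["allowed_domains"] = fetch_domains  # subdomains are covered
        configs.append(entry)
    return {"type": "agent_toolset_20260401",
            "default_config": {"enabled": False},
            "configs": configs}


def custom_tool_result(custom_tool_use_id: str, text: str) -> dict:
    """Event to send after running a custom tool client-side."""
    return {"type": "user.custom_tool_result",
            "custom_tool_use_id": custom_tool_use_id,
            "content": [{"type": "text", "text": text}]}  # assumed shape


tools = [
    allow_only(["read", "grep", "web_fetch"], ["example.com"]),  # hypothetical domain
    {   # Hypothetical custom tool: related ops behind one `action` param.
        "type": "custom",
        "name": "tickets_manage",
        "description": "Open or close a support ticket. Returns the ticket id and status.",
        "input_schema": {
            "type": "object",
            "properties": {"action": {"type": "string", "enum": ["open", "close"]},
                           "ticket_id": {"type": "string"}},
            "required": ["action"],
        },
    },
]
```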

---

## Outcomes (the "definition of done" loop)

Elevates a session from conversation to graded work. Send `user.define_outcome` after creating the session (no separate `user.message` needed; the agent starts immediately), or pass it as the single `user.define_outcome` in the session's `initial_events` to create and start in one call.

- **Fields:** `description` (the task), `rubric` (**required**), `max_iterations` (optional, **default 3, max 20**).
- **Rubric:** markdown with explicit per-criterion checks. Either inline `{"type":"text","content":"…"}` or `{"type":"file","file_id":"…"}` (upload it once through the Files API and reuse it across sessions).
- **Grader:** auto-provisioned, **separate context window** (isolated from the agent's choices); returns a pass/fail explanation that is fed back to the agent for the next iteration.
- **Results** (`span.outcome_evaluation_end.result`): `satisfied` (→ idle) · `needs_revision` (new cycle) · `max_iterations_reached` (one final acknowledgment turn, no further evaluation, → idle) · `failed` (rubric fundamentally mismatched with the task, → idle) · `interrupted`.
- **Only one outcome at a time**, but chainable (send a new `user.define_outcome` after the prior outcome's terminal event). Outcome sessions still accept `user.message` steering. `user.interrupt` marks the current evaluation `interrupted`.
- **Check status:** stream `span.outcome_evaluation_end`, or poll `GET /v1/sessions/:id` → `outcome_evaluations[].result`.
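
A sketch of building the outcome event and deciding when an outcome is over. Both helpers, the task and the rubric text are hypothetical.

```python
# Every result except needs_revision ends the current outcome.
TERMINAL_RESULTS = {"satisfied", "max_iterations_reached", "failed", "interrupted"}


def define_outcome(description: str, rubric_md: str, max_iterations: int = 3) -> dict:
    """Hypothetical helper: build a user.define_outcome event with an inline rubric."""
    if max_iterations > 20:  # 20 is the documented max
        raise ValueError("max_iterations must be at most 20")
    return {"type": "user.define_outcome",
            "description": description,
            "rubric": {"type": "text", "content": rubric_md},
            "max_iterations": max_iterations}


def outcome_finished(event: dict) -> bool:
    """True once the grader has emitted a terminal evaluation result."""
    return (event["type"] == "span.outcome_evaluation_end"
            and event["result"] in TERMINAL_RESULTS)


# Hypothetical task: each rubric line is one checkable criterion.
outcome = define_outcome(
    "Summarize the uploaded CSV",
    "- /mnt/session/outputs/summary.md exists\n- It states the row count",
    max_iterations=5,
)
```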

---

## Permission policies (safety rails)

Govern server-executed tools (agent toolset + MCP toolset). NOT custom tools (you gate those yourself).

- **Types:** `always_allow` (runs with no confirmation) · `always_ask` (pause → wait for your `user.tool_confirmation`) · `auto` (`{"type":"auto"}`). Under `auto` the server evaluates each call from the tool, its input and the session so far, then does one of three things: runs it, denies it (the agent gets an error tool result and your client cannot override it), or pauses for your approval exactly like `always_ask`. **`auto` is not a human checkpoint**: a call the server judges safe runs before anyone sees it; put `always_ask` on any tool a person must review.
- **Defaults:** agent toolset → `always_allow`; **MCP toolset → `always_ask`** (so new MCP tools can't run unapproved). No toolset uses `auto` unless you set it.
- **Set:** `default_config.permission_policy` on the toolset; override per-tool in `configs[].permission_policy` (e.g. allow everything but `always_ask` on `bash`).
- **Confirmation flow:** `agent.tool_use`/`agent.mcp_tool_use` → `session.status_idle` `requires_action` (ids in `stop_reason.event_ids`) → send `user.tool_confirmation` per id with `result:"allow"|"deny"` (+ optional `deny_message`). Same flow when an `auto` call comes back undetermined.
- **See what happened:** every `agent.tool_use` / `agent.mcp_tool_use` event carries `evaluated_permission` (`allow` | `ask` | `deny`) and usually an `evaluation` object naming the policy that produced it (under `auto`, also a `reason_code` such as `indeterminate` or `high_risk`). Only `ask` events accept a `user.tool_confirmation` — confirming anything else is a 400.
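
A sketch of the "allow everything but ask on `bash`" policy and the confirmation step. The helper and the `approve` callback are hypothetical.

```python
from typing import Callable

toolset = {
    "type": "agent_toolset_20260401",
    "default_config": {"permission_policy": {"type": "always_allow"}},
    "configs": [{"name": "bash", "permission_policy": {"type": "always_ask"}}],
}


def confirmations(idle_event: dict, tool_events: dict[str, dict],
                  approve: Callable[[dict], bool]) -> list[dict]:
    """Hypothetical helper: one confirmation per waiting `ask` event."""
    stop = idle_event["stop_reason"]
    if stop["type"] != "requires_action":
        return []
    replies = []
    for event_id in stop["event_ids"]:
        event = tool_events.get(event_id, {})
        if event.get("evaluated_permission") != "ask":
            continue  # confirming anything else would be a 400
        reply = {"type": "user.tool_confirmation",
                 "tool_use_id": event_id,
                 "result": "allow" if approve(event) else "deny"}
        if reply["result"] == "deny":
            reply["deny_message"] = "Rejected by reviewer."
        replies.append(reply)
    return replies
```

Filtering on `evaluated_permission` also skips custom tool calls that aren't marked `ask`, which idle with `requires_action` too but need a `user.custom_tool_result` instead.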

---

## Skills

Filesystem-based, on-demand expertise. Two routes in: the agent's `skills[]` array, or a mounted GitHub repo. `skills[]` entries: `type` (`anthropic` | `custom`), `skill_id`, `version` (optional for both types; pin or `latest`, the default).
- **Prebuilt Anthropic skills:** document tasks — `xlsx`, `docx`, `pptx`, `pdf` (use short name as `skill_id`).
- **Custom skills:** author + upload to workspace through the Skills API (`POST /v1/skills`, zip or files → `skill_*` id). The Skills API is out of beta — no beta header on `/v1/skills` itself; attaching skills to an agent is still a Managed Agents (beta) call.
- **Skills from a repo:** when a session mounts a repo as a `github_repository` resource, skills at exactly `.claude/skills/<name>/SKILL.md` in the repo root are discovered automatically at session start — no upload, no `skills[]` entry. Cloud sandboxes only; needs the `read` tool (on by default); scanned once at session start from the checked-out branch/commit. Repository skills are agent instructions, so **mount only repos you trust**.
- **Limit: 500 skills per session** (deduplicated across all agents in a multiagent session); more skills = slower sandbox start, so attach only what the agent needs.
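
Since repository skills are instructions, it is worth listing what a repo would load before mounting it. A local sketch of the documented path rule (not the platform's scanner); `discover_repo_skills` and the sample directory names are hypothetical.

```python
import tempfile
from pathlib import Path


def discover_repo_skills(repo_root: Path) -> list[str]:
    """Names of skills at exactly .claude/skills/<name>/SKILL.md."""
    skills_dir = repo_root / ".claude" / "skills"
    # A single "*" matches one directory level, so deeper files are ignored.
    return sorted(p.parent.name for p in skills_dir.glob("*/SKILL.md"))


with tempfile.TemporaryDirectory() as tmp:
    root = Path(tmp)
    # Hypothetical layout: only the first path matches the rule.
    for rel in (".claude/skills/triage/SKILL.md",
                ".claude/skills/group/nested/SKILL.md",
                "pkg/.claude/skills/other/SKILL.md"):
        path = root / rel
        path.parent.mkdir(parents=True)
        path.write_text("# skill\n")
    found = discover_repo_skills(root)  # → ['triage']
```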

---

## Memory stores (cross-session persistence — the "managed" payoff)

Workspace-scoped collections of text docs that survive across sessions. Without one, every session starts fresh.

- **Header:** the docs' calls to `/v1/memory_stores` and its sub-resources send `anthropic-beta: agent-memory-2026-07-22` **in place of** `managed-agents-2026-04-01` (both together → 400). The SDKs and the `ant` CLI switch automatically; in raw curl it is one header value to swap for that call — replace, never append. Attaching a store to a session is a session call, so that keeps `managed-agents-2026-04-01`.
- **Create:** `name` + `description` (description shown to agent). ID `memstore_…`. Seed via `memories.create` (`path` + `content`).
- **Attach:** in session `resources[]` as `{type:"memory_store", memory_store_id, access, instructions}`. **Only at session creation.** `access`: `read_write` (default) | `read_only`. `instructions` ≤ 4096 chars.
- **Runtime:** each store is mounted as its own directory under `/mnt/memory/` (a slug of the store name, e.g. "Demo Memory" → `/mnt/memory/demo-memory/`; the exact path is `mount_path` on the session's resource); agent reads/writes with normal file tools (agent toolset required); a mount note is auto-added to the system prompt. Writes sync back across sessions sharing the store.
- **Limits:** memory ≤ 100 kB (~25k tokens); **≤ 10,000 memories/store**; **≤ 8 stores/session**. Use many small focused files + multiple scoped stores (per-user, shared read-only reference, etc.).
- **Audit:** every write creates an immutable **memory version** (`memver_…`); list/retrieve/redact; retained 30 days (recent versions are always kept). No restore endpoint: to roll back, write the old `content` again. Optimistic concurrency via a `content_sha256` precondition.
- **Security warning:** with `read_write` + untrusted input, a prompt injection can poison memory for future sessions. Use `read_only` for reference material.
- **Manage:** retrieve/update/list/archive (one-way, read-only)/delete.
- **Self-hosted sandboxes:** sessions on a self-hosted environment can attach memory stores too (the only resource type they accept). The Python / TypeScript / Go **SDK worker** downloads each store to its `mount_path` and syncs changes back on an interval; the `ant beta:worker` CLI worker does not mount them. Memory stores on self-hosted environments are not available on Claude Platform on AWS.
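
A sketch of the attach payload and the idea behind the `content_sha256` precondition, modeled on a plain dict. The helper names and the sample values are hypothetical; the session resource's `mount_path` is the source for the mount path.

```python
import hashlib


def sha256(text: str) -> str:
    # content_sha256 is the lowercase hex SHA-256 digest of the UTF-8 content.
    return hashlib.sha256(text.encode("utf-8")).hexdigest()


def guarded_write(store: dict[str, str], path: str, content: str,
                  content_sha256: str) -> bool:
    """Local model: write only if nobody changed the memory since it was read."""
    if sha256(store[path]) != content_sha256:
        return False  # stale read: re-fetch, merge, try again
    store[path] = content
    return True


resource = {
    "type": "memory_store",
    "memory_store_id": "memstore_example",  # hypothetical id
    "access": "read_only",  # use read_only for reference material
    "instructions": "Check these notes before starting.",
}
```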

---

## Vaults & credentials (auth without your own secret store)

Register third-party creds once, reference by `vault_ids` at session creation. Anthropic handles OAuth refresh. **Workspace-scoped** (anyone with a workspace key can reference; revoke by delete/archive).

- **Vault:** `display_name` + optional `metadata`. ID `vlt_…`.
- **Credential categories** (all secret values are **write-only**, never returned):
  - **`mcp_oauth`** — keyed by `mcp_server_url`; `access_token` + `expires_at` + optional `refresh` block (Anthropic auto-refreshes; `token_endpoint_auth.type` ∈ `none`/`client_secret_basic`/`client_secret_post`).
  - **`static_bearer`** — keyed by `mcp_server_url`; fixed `token`.
  - **`environment_variable`**: keyed by `secret_name`; the sandbox holds an opaque placeholder that is **substituted at egress only** (the agent never sees the value). Optional `injection_location` `{header, body}` scopes where in the outbound request it is substituted (API default: both; credentials created in the Console: header only). Has its own `networking.allowed_hosts`, which controls which hosts the secret is used for and is separate from env-level networking; both must allow the host. Not yet supported on self-hosted. Breaks SigV4/signature-based clients, because the signature is computed over the placeholder rather than the real secret.
- **Runtime:** an MCP server with no matching credential gets an unauthenticated connection. The first matching vault wins. Constraints: keys are unique per vault and immutable (archive + recreate to change), ≤ 20 creds/vault.
- **Rotation:** you can update the secret value and `display_name`, plus `injection_location` on environment-variable credentials (structural fields are locked). Credentials are re-resolved periodically, which propagates rotation/archival to running sessions. Diagnose OAuth refresh failures via `…/mcp_oauth_validate` (`valid`/`invalid`/`unknown`). Webhooks: `vault.archived/deleted`, `vault_credential.archived/deleted/refresh_failed`.
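
The "first matching vault wins" rule can be modeled locally. This sketch assumes "first" means `vault_ids` order and compares URLs as exact strings (the platform normalizes them first); the helper, vault ids and URL are hypothetical.

```python
from typing import Optional


def resolve_vault(server_url: str, vault_ids: list[str],
                  vaults: dict[str, list[dict]]) -> Optional[str]:
    """Return the id of the vault whose credential would be used, if any."""
    for vault_id in vault_ids:  # assumption: list order decides precedence
        for credential in vaults[vault_id]:
            if credential["auth"].get("mcp_server_url") == server_url:
                return vault_id
    return None  # no match: the connection is unauthenticated


# Hypothetical data: two vaults hold a credential for the same server.
URL = "https://mcp.example.com/mcp"
vaults = {
    "vlt_user": [{"auth": {"type": "mcp_oauth", "mcp_server_url": URL}}],
    "vlt_team": [{"auth": {"type": "static_bearer", "mcp_server_url": URL}}],
}
chosen = resolve_vault(URL, ["vlt_user", "vlt_team"], vaults)  # → 'vlt_user'
```

Under that assumption, listing a per-user vault ahead of a shared one lets personal credentials override the team default.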

---

## Multi-agent sessions

One **coordinator** delegates to a roster of agents, each in its own **session thread** (context-isolated). All threads share the sandbox, filesystem, and vault credentials; tools/MCP/context are NOT shared.

- **Declare:** `multiagent:{type:"coordinator", agents:[…]}` on the coordinator agent. Roster entries: `{type:"agent",id}` (latest at create time), `{type:"agent",id,version}` (pinned), `{type:"self"}` (spawn copies), or `{type:"advisor", model:"<model id>"}` (an advisor, below). Roster snapshotted at coordinator create/update — update the coordinator to pick up newer sub-agent versions.
- **Advisor:** at most one `{type:"advisor", model}` roster entry (can be the only entry) — a model the **primary thread** consults mid-turn for strategic guidance (plan, get unstuck, review before finishing). Must be at least as capable as the agent's own model (else 400). Not a roster agent: the coordinator can't message it, roster agents can't consult it. Each consultation = a short-lived `anthropic.advisor` thread, billed at the advisor model's rates; a failed one never fails the turn.
- **Depth 1 only.** ≤ 20 unique agents in roster; ≤ **25 concurrent threads** (coordinator may call multiple copies of one agent; advisor consultation threads don't count).
- **Threads:** primary thread = session-level stream (condensed view: start/end of subagents + blocking events). Drill into a thread via `/v1/sessions/:id/threads/:tid/stream`. List threads; interrupt a thread (`user.interrupt` + `session_thread_id`); archive an idle thread to free a slot under the 25-thread cap.
- **Patterns:** parallelization, specialization, escalation. MCP servers are agent-scoped; vault creds are session-scoped (apply to all threads — supply a cred for every MCP server used across agents).
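
A sketch of a roster using all four entry forms, with a check for the one-advisor limit above. The agent ids and `check_roster` are hypothetical.

```python
def check_roster(multiagent: dict) -> list[str]:
    """Hypothetical pre-flight check; returns a list of problems found."""
    roster = multiagent["agents"]
    problems = []
    if sum(entry["type"] == "advisor" for entry in roster) > 1:
        problems.append("at most one advisor")
    return problems


multiagent = {
    "type": "coordinator",
    "agents": [
        {"type": "agent", "id": "agent_research"},  # hypothetical; latest at create
        {"type": "agent", "id": "agent_review", "version": 2},  # hypothetical; pinned
        {"type": "self"},  # coordinator may spawn copies of itself
        {"type": "advisor", "model": "claude-opus-5-5"},
    ],
}
```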

---

## MCP connectivity

- **Remote MCP servers** over HTTP (streamable HTTP transport; servers that only speak the deprecated SSE transport still work through an automatic fallback). Declare on agent: `mcp_servers:[{type:"url", name, url}]` + a `mcp_toolset` tool entry referencing `mcp_server_name` — every server needs a toolset entry and vice versa, ≤ 20 servers per agent.
- **Private servers** via **MCP tunnels** (limited research preview — request access).
- Auth via vaults: the credential's `mcp_server_url` must point at the same server as the agent's `mcp_servers[].url`. Both URLs are normalized before matching: host case, a default port and a trailing slash don't matter, but a different path, subdomain or non-default port breaks the match.
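
Both MCP rules (server/toolset pairing and URL matching) can be checked before creating a session. A sketch of the rules as described here, not the platform's matcher; the helper names are hypothetical.

```python
from urllib.parse import urlsplit

DEFAULT_PORTS = {"http": 80, "https": 443}


def match_key(url: str) -> tuple:
    """Normalize host case, default port and trailing slash."""
    parts = urlsplit(url)  # .hostname is already lowercased
    port = parts.port or DEFAULT_PORTS.get(parts.scheme)
    return (parts.hostname, port, parts.path.rstrip("/"))


def same_server(credential_url: str, agent_url: str) -> bool:
    return match_key(credential_url) == match_key(agent_url)


def unpaired(agent: dict) -> set[str]:
    """Names that appear as a server or as a toolset, but not as both."""
    servers = {s["name"] for s in agent.get("mcp_servers", [])}
    toolsets = {t["mcp_server_name"] for t in agent.get("tools", [])
                if t["type"] == "mcp_toolset"}
    return servers ^ toolsets  # symmetric difference
```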

---

## Files API

- Upload (`POST /v1/files`) — used for rubric files, inputs. The Files API is out of beta: no `files-api-2025-04-14` header needed any more (requests that still send it keep working, with the older response shapes).
- Mount an uploaded file into a session: `resources[]` entry `{type:"file", file_id, mount_path}` → lands read-only under `/mnt/session/uploads/`. ≤ 500 files/session.
- List session outputs: `/v1/files?scope_id=<session_id>` — the `scope_id` filter is the one part that still needs the `managed-agents-2026-04-01` header; download `/v1/files/:id/content`.
- Files you upload are independent resources; deletable anytime; survive session deletion. Files a session produced are scoped to that session and are deleted with it.
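
A sketch of the request pieces for mounting an input and collecting a session's outputs, without sending anything. The helper names, file id and `mount_path` value are hypothetical, and auth headers are left out.

```python
from urllib.parse import urlencode

API_BASE = "https://api.anthropic.com/v1"


def list_outputs_request(session_id: str) -> tuple[str, dict[str, str]]:
    """URL and headers for listing files a session produced."""
    url = f"{API_BASE}/files?{urlencode({'scope_id': session_id})}"
    headers = {"anthropic-version": "2023-06-01",
               # The scope_id filter still needs the Managed Agents beta header.
               "anthropic-beta": "managed-agents-2026-04-01"}
    return url, headers


def download_url(file_id: str) -> str:
    return f"{API_BASE}/files/{file_id}/content"


# resources[] entry; the id and mount_path are hypothetical values.
input_file = {"type": "file", "file_id": "file_example", "mount_path": "/data.csv"}
```

Run the list-and-download step before deleting the session, since its outputs are deleted with it.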

---

## Scheduled deployments (native cron — "runs without you")

Launched ~June 2026. A **deployment** kicks off sessions autonomously on a recurring cron schedule — **no external scheduler needed**. ID `depl_…`.

- **Create** `POST /v1/deployments`: `name`, `agent` (id/pinned), `environment_id`, **`initial_events`** (at least one `user.message` or `user.define_outcome` to start each run's work; unlike a session's `initial_events`, a deployment's also accept `system.message`), `schedule:{type:"cron", expression, timezone}`. Optionally attach **files**, **GitHub**, **memory stores**, **vaults** (same session config surface), and a **`budget`** (same shape as a session budget; caps every run separately, not the deployment's cumulative spend; unlike a session's it can be cleared with `null` and set again).
- **Schedule:** standard 5-field POSIX cron (`min hour dom month dow`), **minute granularity**; `timezone` = IANA id; **wall-clock DST** (literal local time: nonexistent spring-forward times are skipped and fall-back times fire twice, so avoid 1–3 AM or use UTC if that matters). Actual firing is jittered to spread load: up to 15% of the interval between runs, minimum 5 s, maximum 9 min. The response returns `schedule.upcoming_runs_at` (next fire times) so you can confirm the schedule. Console has a cron builder/validator at `/workspaces/default/deployments`.
- **Each firing → a session.** Tracked as a **deployment run** (`drun_…`) with `trigger_context:{type:"schedule"|"manual", scheduled_at}`. Success → `session_id`; failure → `error.type` (e.g. `environment_archived_error`, `agent_archived_error`, `session_rate_limited_error`). List `GET /v1/deployment_runs?deployment_id=…` (filter `has_error=true`). A rate-limited trigger is recorded but not retried; the deployment tries again at the next scheduled occurrence.
- **Lifecycle:** **pause** (suppress future triggers; running sessions continue; manual `run` still allowed; sets `paused_reason`) · **unpause** (resume from next occurrence, no backfill) · **archive** (terminal). **Manual run:** `POST /v1/deployments/:id/run` — fires immediately (test before committing to the schedule).
- **Auto-behavior:** if the agent is archived/deleted, the deployment auto-archives. If a subagent, the environment or a vault it needs is archived, the next run is recorded as failed and the deployment auto-**pauses** so you can fix + resume.
- **Limit: 1,000 deployments/org** (contact support for more).
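
A sketch of a `POST /v1/deployments` body and of the jitter bound. The ids, name, schedule and task are hypothetical, and reading the jitter rule as "15% of the interval, clamped to 5 s through 9 min" is an assumption.

```python
def max_jitter_seconds(interval_seconds: float) -> float:
    """Assumed reading: clamp 15% of the interval to [5 s, 540 s]."""
    return min(max(interval_seconds * 15 / 100, 5), 9 * 60)


deployment = {
    "name": "weekday-digest",  # hypothetical
    "agent": "agent_example",  # hypothetical id; string form = latest version
    "environment_id": "env_example",  # hypothetical id
    "initial_events": [{
        "type": "user.message",
        "content": [{"type": "text", "text": "Write the daily digest."}],
    }],
    # 09:00 Monday to Friday, outside the 1-3 AM DST window.
    "schedule": {"type": "cron", "expression": "0 9 * * 1-5",
                 "timezone": "America/New_York"},
    # Caps each run at $5.00, not the deployment's cumulative spend.
    "budget": {"type": "limit",
               "max_list_cost": {"amount": "500", "currency": "USD"}},
}
```

Since 15% of an hour is 9 minutes, any schedule that fires hourly or less often can start up to 9 minutes late under this reading.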

This is the real path to a "managed agent that works while you sleep" — a single API call, fully hosted.

---

## Dreams (research preview — needs `dreaming-2026-04-21` header + access)

Async job that reads a memory store + 1–100 past session transcripts and produces a **new, reorganized output memory store** (deduplicates, replaces stale entries, surfaces insights). By default the input store is not modified, so you can review the output and keep or discard it. Models (research preview): `claude-opus-5`, `claude-fable-5`, `claude-opus-4-8`, `claude-opus-4-7`, `claude-sonnet-5`, `claude-sonnet-4-6`. Statuses: pending/running/completed/failed/canceled. Billed at standard token rates (`usage` reports totals). Use it to keep memory stores under their 10,000-memory cap.

---

## Rate limits & key limits

- API: create endpoints **300 req/min**; read endpoints **1,200 req/min** (per org). Plus org spend limits + tier rate limits.
- Outcome `max_iterations`: default 3, max 20. Skills: 500/session. Files: 500/session. Memory: 100 kB/memory, 10,000/store, 8 stores/session. Multiagent: 20 roster, 25 threads, depth 1. MCP servers: 20/agent. Vault: 20 creds. Sandbox state: 30 days from sandbox creation.
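
Spread evenly, those rates are one create call per 0.2 s and one read call per 0.05 s. A minimal client-side pacer, assuming a single process owns the org's whole quota; `Pacer` is hypothetical and even spacing is just one way to stay under the limits.

```python
import time
from typing import Callable

LIMITS_PER_MIN = {"create": 300, "read": 1200}


class Pacer:
    """Hypothetical helper: space calls at least 60/limit seconds apart."""

    def __init__(self, kind: str,
                 clock: Callable[[], float] = time.monotonic,
                 sleep: Callable[[float], None] = time.sleep) -> None:
        self.interval = 60 / LIMITS_PER_MIN[kind]
        self._clock, self._sleep = clock, sleep
        self._next = clock()  # the first call may go immediately

    def wait(self) -> None:
        """Block until the next call slot, then reserve the one after it."""
        now = self._clock()
        if now < self._next:
            self._sleep(self._next - now)
        self._next = max(now, self._next) + self.interval
```

The limits are per org, so several workers would each need a share of the quota.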

---

## ⚠️ Notable constraints

- **Scheduling IS native**: see Scheduled deployments above (`POST /v1/deployments`, cron + timezone). The doc lives at `/managed-agents/scheduled-deployments` (the `/deployments` path 404s).
- **Spend caps are per session, not per agent** — a session `budget` (see Session) is a hard cap on one session's list cost, and a deployment applies its `budget` to each run separately; there is no cumulative per-agent or per-deployment cap. Organization/workspace spend limits in the Console still apply on top.
- Not ZDR / not HIPAA-eligible (stateful by design).
- `system.message` mid-session only works on a short list of newer models — see Events.
- Webhooks exist for session, vault, agent, deployment, deployment-run, environment and memory-store lifecycle events (`/managed-agents/webhooks`; some names differ from the stream's, e.g. `session.status_idled`, and there is a `session.budget_reached`) — an alternative to polling/streaming for unattended deployments.

---

## Design implications for the 60-minute skill (technical founder)

1. **Happy path is short:** agent → environment → session → `user.define_outcome`. A technical founder can run curl/`ant`/SDK directly — expose it, don't hide it.
2. **The "managed agent" payoff = Outcomes + Memory.** Outcomes give a self-grading stop condition (the safety rail + quality loop). A memory store is what makes run #10 smarter than run #1 — strong candidate for the headline differentiator vs. a chat.
3. **Safety rails are first-class & native:** `always_ask` permission policies, `limited` networking allowlist, `read_only` memory, `max_iterations` bound, a per-session `budget`, workspace spend limit. Use these instead of hand-rolled guardrails.
4. **"Runs without you" is native and one call** — a **scheduled deployment** (cron + timezone + initial events) is the headline "this is a *worker*, not a chat" moment. The 60-min arc can credibly end with the founder's agent live on a recurring schedule. Use a **manual `run`** to test it instantly before trusting the cron.
5. **Iteration is cheap & version-safe:** sharper rubric = edit + re-kickoff (no agent version bump); prompt/tool change = agent update (new version). Sessions resume from their checkpoint until the sandbox is 30 days old.
